---
title: Reducing latency
url: https://platform.claude.com/docs/en/test-and-evaluate/strengthen-guardrails/reduce-latency
description: Reduce Claude's response latency by choosing a faster model such as Claude Haiku 5.5, trimming prompt and output tokens, and streaming responses.
---

Latency is the time it takes the model to process a prompt and generate an output. It depends on factors such as the size of the model, the complexity of the prompt, and the infrastructure behind both the model and the interface you use to reach it.

<Note>
  First engineer a prompt that works well without model or prompt constraints, and then apply latency reduction strategies. Reducing latency prematurely might prevent you from discovering what top performance looks like.
</Note>

***

## How to measure latency

Two measurements come up often when discussing latency:

* **Baseline latency:** The time the model takes to process the prompt and generate the response, without factoring in input and output tokens per second. It gives a general idea of the model’s speed.
* **Time to first token (TTFT):** The time from when the prompt is sent until the model generates the first token of the response. It’s particularly relevant when you stream responses (covered later on this page) and want to provide a responsive experience to your users.

For a more in-depth understanding of these terms, see the [glossary](https://platform.claude.com/docs/en/about-claude/glossary).
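
You can approximate TTFT and end-to-end response time from the client side by timing a streamed request. The following is a minimal sketch, assuming `client` is an `anthropic.Anthropic()` instance from the Python SDK. The names `LatencySample`, `measure_latency`, and `claude_text_chunks` are hypothetical helpers for illustration, not part of the SDK.

```python
import time
from dataclasses import dataclass
from typing import Callable, Iterable, Iterator, Optional


@dataclass
class LatencySample:
    """Hypothetical container for one timed request."""

    ttft_s: Optional[float]  # None if no text arrived
    total_s: float


def measure_latency(
    chunks: Iterable[str], clock: Callable[[], float] = time.perf_counter
) -> LatencySample:
    """Hypothetical helper: time the first non-empty chunk and the full stream."""
    start = clock()
    ttft = None
    for chunk in chunks:
        if ttft is None and chunk:
            ttft = clock() - start
    return LatencySample(ttft_s=ttft, total_s=clock() - start)


def claude_text_chunks(client, **params) -> Iterator[str]:
    """Hypothetical helper: yield text deltas from a streamed request.

    Assumes `client` is an anthropic.Anthropic() instance. Because this is a
    generator, the request is sent on the first iteration, after the timer starts.
    """
    with client.messages.stream(**params) as stream:
        yield from stream.text_stream
```

Pass `claude_text_chunks(client, ...)` with your `model`, `max_tokens`, and `messages` arguments to `measure_latency`. Client-side timings include network time, and because this sketch reads only text deltas, any thinking that precedes the first text counts toward its TTFT. Repeat the measurement several times, because a single sample is noisy.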

***

## How to reduce latency

### 1. Choose the right model

One of the most direct ways to reduce latency is to use the right model for your use case. Anthropic offers a [range of models](https://platform.claude.com/docs/en/models/overview) with different capabilities and performance characteristics. Choose the one that best balances your speed and output quality requirements.

For speed-critical applications, **Claude Haiku 5.5** offers the fastest response times while maintaining high intelligence. [Effort](https://platform.claude.com/docs/en/build-with-claude/effort) is its main control for speed and cost. See [Use effort to control thinking](https://platform.claude.com/docs/en/build-with-claude/prompt-engineering/prompting-claude-haiku-5-5#use-effort-to-control-thinking). The following example runs it at `low`, the cheapest and fastest level, and leaves room in `max_tokens` for thinking:

<CodeGroup>
  ```bash cURL
  # For time-sensitive applications, use Claude Haiku 5.5 at low effort
  curl https://api.anthropic.com/v1/messages \
    -H "x-api-key: $ANTHROPIC_API_KEY" \
    -H "anthropic-version: 2026-10-21" \
    -H "content-type: application/json" \
    -d '{
      "model": "claude-haiku-5-5",
      "max_tokens": 1024,
      "output_config": {"effort": "low"},
      "messages": [{"role": "user", "content": "Summarize this customer feedback in 2 sentences: [feedback text]"}]
    }'
  ```

  ```bash CLI
  # For time-sensitive applications, use Claude Haiku 5.5 at low effort
  ant messages create \
    --model claude-haiku-5-5 \
    --max-tokens 1024 \
    --output-config '{effort: low}' \
    --message '{"role": "user", "content": "Summarize this customer feedback in 2 sentences: [feedback text]"}'
  ```

  ```python Python
  import anthropic

  client = anthropic.Anthropic()

  # For time-sensitive applications, use Claude Haiku 5.5 at low effort
  message = client.messages.create(
      model="claude-haiku-5-5",
      max_tokens=1024,
      output_config={"effort": "low"},
      messages=[
          {
              "role": "user",
              "content": "Summarize this customer feedback in 2 sentences: [feedback text]",
          }
      ],
  )
  print(next(block.text for block in message.content if block.type == "text"))
  ```

  ```typescript TypeScript
  import Anthropic from "@anthropic-ai/sdk";

  const client = new Anthropic();

  // For time-sensitive applications, use Claude Haiku 5.5 at low effort
  const message = await client.messages.create({
    model: "claude-haiku-5-5",
    max_tokens: 1024,
    output_config: { effort: "low" },
    messages: [
      {
        role: "user",
        content: "Summarize this customer feedback in 2 sentences: [feedback text]"
      }
    ]
  });
  const textBlock = message.content.find((block) => block.type === "text");
  console.log(textBlock?.text);
  ```

  ```csharp C#
  using Anthropic;
  using Anthropic.Models.Messages;

  AnthropicClient client = new();

  // For time-sensitive applications, use Claude Haiku 5.5 at low effort
  var parameters = new MessageCreateParams
  {
      Model = Model.ClaudeHaiku5_5,
      MaxTokens = 1024,
      OutputConfig = new() { Effort = Effort.Low },
      Messages = [
          new UserMessageParam
          {
              Content = "Summarize this customer feedback in 2 sentences: [feedback text]"
          }
      ]
  };
  var message = await client.Messages.Create(parameters);
  foreach (var block in message.Content)
  {
      if (block.TryPickText(out var textBlock))
      {
          Console.WriteLine(textBlock.Text);
          break;
      }
  }
  ```

  ```go Go
  package main

  import (
  	"context"
  	"fmt"
  	"log"

  	"github.com/anthropics/anthropic-sdk-go/v2"
  )

  func main() {
  	client := anthropic.NewClient()

  	// For time-sensitive applications, use Claude Haiku 5.5 at low effort
  	message, err := client.Messages.New(context.TODO(), anthropic.MessageNewParams{
  		Model:     anthropic.ModelClaudeHaiku5_5,
  		MaxTokens: 1024,
  		OutputConfig: anthropic.OutputConfigParam{
  			Effort: anthropic.OutputConfigEffortLow,
  		},
  		Messages: []anthropic.MessageParam{
  			anthropic.NewUserMessage(anthropic.NewTextBlock("Summarize this customer feedback in 2 sentences: [feedback text]")),
  		},
  	})
  	if err != nil {
  		log.Fatal(err)
  	}
  	for _, block := range message.Content {
  		if textBlock, ok := block.AsAny().(anthropic.TextBlock); ok {
  			fmt.Println(textBlock.Text)
  			break
  		}
  	}
  }
  ```

  ```java Java
  import com.anthropic.client.AnthropicClient;
  import com.anthropic.client.okhttp.AnthropicOkHttpClient;
  import com.anthropic.models.messages.*;

  void main() {
      AnthropicClient client = AnthropicOkHttpClient.fromEnv();

      // For time-sensitive applications, use Claude Haiku 5.5 at low effort
      MessageCreateParams params = MessageCreateParams.builder()
          .model(Model.CLAUDE_HAIKU_5_5)
          .maxTokens(1024L)
          .outputConfig(OutputConfig.builder()
              .effort(OutputConfig.Effort.LOW)
              .build())
          .addUserMessage("Summarize this customer feedback in 2 sentences: [feedback text]")
          .build();
      Message message = client.messages().create(params);
      IO.println(message.content().stream()
          .flatMap(block -> block.text().stream())
          .map(TextBlock::text)
          .findFirst()
          .orElse(""));
  }
  ```

  ```php PHP
  <?php

  require_once __DIR__ . '/vendor/autoload.php';

  use Anthropic\Client;

  $client = new Client();

  // For time-sensitive applications, use Claude Haiku 5.5 at low effort
  $message = $client->messages->create(
      maxTokens: 1024,
      messages: [['role' => 'user', 'content' => 'Summarize this customer feedback in 2 sentences: [feedback text]']],
      model: 'claude-haiku-5-5',
      outputConfig: ['effort' => 'low'],
  );
  foreach ($message->content as $block) {
      if ($block->type === 'text') {
          echo $block->text;
          break;
      }
  }
  ```

  ```ruby Ruby
  require "anthropic"

  client = Anthropic::Client.new

  # For time-sensitive applications, use Claude Haiku 5.5 at low effort
  message = client.messages.create(
    model: Anthropic::Model::CLAUDE_HAIKU_5_5,
    max_tokens: 1024,
    output_config: { effort: :low },
    messages: [{ role: "user", content: "Summarize this customer feedback in 2 sentences: [feedback text]" }]
  )
  puts message.content.find { |block| block.type == :text }&.text
  ```

  ```rust Rust
  let client = Client::from_env()?;

  // For time-sensitive applications, use Claude Haiku 5.5 at low effort
  let prompt = "Summarize this customer feedback in 2 sentences: [feedback text]";
  let params = MessageCreateParams::builder()
      .model(Model::ClaudeHaiku5_5)
      .max_tokens(1024)
      .output_config(OutputConfig::new().effort(EffortLevel::Low))
      .messages([MessageParam::user(prompt)])
      .build();
  let message = client.messages().create(params).await?;
  println!("{}", message.text());
  ```
</CodeGroup>

For more details about model metrics, see [Models overview](https://platform.claude.com/docs/en/models/overview).
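
One way to balance speed and quality is to pick the fastest model and effort combination that still meets your quality bar. The following is a minimal sketch, assuming you have already collected latency samples and a quality score for each combination with your own evaluation. `Candidate`, `fastest_passing`, and the 0 to 1 quality scale are hypothetical names and conventions for illustration.

```python
from dataclasses import dataclass
from statistics import median


@dataclass
class Candidate:
    """Hypothetical record for one model and effort combination."""

    name: str
    latencies_s: list[float]  # repeated measurements from your own runs
    quality: float  # assumed 0 to 1 score from your own evaluation


def fastest_passing(candidates: list[Candidate], min_quality: float) -> Candidate:
    """Return the candidate with the lowest median latency that meets the bar."""
    passing = [c for c in candidates if c.quality >= min_quality]
    if not passing:
        raise ValueError("No candidate meets the quality threshold")
    return min(passing, key=lambda c: median(c.latencies_s))
```

Filtering on quality before comparing speed keeps a fast but inadequate option from winning. The median is less sensitive than the mean to an occasional slow request.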

### 2. Optimize prompt and output length

Minimize the number of tokens in both your input prompt and the expected output without sacrificing output quality. The fewer tokens the model has to process and generate, the faster it responds.
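
A rough linear model can show where trimming tokens helps most. The following is a simplified sketch, assuming latency is a fixed overhead plus input processing time plus output generation time. `estimate_latency_s` is a hypothetical helper, and the rates are placeholders, not measurements of any Claude model.

```python
def estimate_latency_s(
    input_tokens: int,
    output_tokens: int,
    overhead_s: float = 0.25,  # placeholder value
    input_tokens_per_s: float = 4000.0,  # placeholder value
    output_tokens_per_s: float = 100.0,  # placeholder value
) -> float:
    """Hypothetical linear estimate: overhead + input time + output time."""
    return (
        overhead_s
        + input_tokens / input_tokens_per_s
        + output_tokens / output_tokens_per_s
    )


print(estimate_latency_s(2000, 400))  # baseline: 4.75
print(estimate_latency_s(1000, 400))  # half the input: 4.5
print(estimate_latency_s(2000, 200))  # half the output: 2.75
```

Output tokens are generated one after another, so each one typically costs more time than an input token. Under these placeholder rates, halving the output saves more time than halving the input. Substitute your own measured rates before drawing conclusions.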

Here are some tips to help you optimize your prompts and outputs:

* **Be clear but concise:** Cut unnecessary details and redundant information from the prompt. Keep in mind that [Claude lacks context](https://platform.claude.com/docs/en/build-with-claude/prompt-engineering/claude-prompting-best-practices#be-clear-and-direct) on your use case and might not make the inferences you intend if instructions are unclear.
* **Ask for shorter responses:** Ask Claude directly to be concise. If its responses are longer than you want, ask it to [reduce its verbosity](https://platform.claude.com/docs/en/build-with-claude/prompt-engineering/claude-prompting-best-practices#communication-style-and-verbosity).
  <Tip>
    Because LLMs process text as [tokens](https://platform.claude.com/docs/en/about-claude/glossary#tokens) rather than words, asking for an exact word count or a word limit is less effective than asking for a sentence or paragraph limit.
  </Tip>
* **Set appropriate output limits:** Use the `max_tokens` parameter to set a hard limit on the length of the generated response.
  <Note>
    When the response reaches the `max_tokens` limit, the API cuts it off, possibly mid-sentence or mid-word. Thinking also counts toward the limit, so leave room for it. This is a blunt technique that might require post-processing. It’s usually most appropriate for multiple-choice or short-answer responses where the answer comes right at the beginning.
  </Note>
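
These tips can be combined: ask for a sentence limit in the prompt, keep `max_tokens` as a backstop, and post-process the text if the limit cuts it off. The following is a minimal sketch, assuming `client` is an `anthropic.Anthropic()` instance. `trim_to_sentence` and `short_summary` are hypothetical helpers, and the punctuation-based sentence detection is a simplification.

```python
import re


def trim_to_sentence(text: str) -> str:
    """Hypothetical helper: drop any partial sentence at the end of `text`."""
    # Simplification: treat ., !, or ? before whitespace or the end as a boundary
    ends = list(re.finditer(r"[.!?](?=\s|$)", text))
    return text[: ends[-1].end()] if ends else text


def short_summary(client, feedback: str) -> str:
    """Hypothetical helper. Assumes `client` is an anthropic.Anthropic() instance."""
    message = client.messages.create(
        model="claude-haiku-5-5",
        max_tokens=1024,  # hard limit used as a backstop
        output_config={"effort": "low"},
        messages=[
            {
                "role": "user",
                # Sentence limit instead of a word limit
                "content": f"Summarize this customer feedback in 2 sentences: {feedback}",
            }
        ],
    )
    text = "".join(block.text for block in message.content if block.type == "text")
    # A stop_reason of "max_tokens" means the response hit the limit
    if message.stop_reason == "max_tokens":
        return trim_to_sentence(text)
    return text
```

The prompt does most of the work of keeping the response short, so the trimming step runs only when the hard limit is reached.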

Finding the right balance among prompt clarity, output quality, and token count might require some experimentation.
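
When you experiment, it can help to compare the input size of each prompt variant before running a full evaluation. The following is a minimal sketch, assuming `client` is an `anthropic.Anthropic()` instance and that the token counting endpoint supports the model you pass. `rank_prompts_by_tokens` is a hypothetical helper.

```python
def rank_prompts_by_tokens(
    client, prompts: dict[str, str], model: str = "claude-haiku-5-5"
) -> list[tuple[str, int]]:
    """Hypothetical helper: return (name, input tokens) pairs, shortest first.

    Assumes `client` is an anthropic.Anthropic() instance and that token
    counting supports `model`.
    """
    counts = []
    for name, prompt in prompts.items():
        result = client.messages.count_tokens(
            model=model,
            messages=[{"role": "user", "content": prompt}],
        )
        counts.append((name, result.input_tokens))
    return sorted(counts, key=lambda item: item[1])
```

Token count covers only one side of the balance, so check the output quality of the shorter variants before adopting one.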

### 3. Stream responses

Streaming sends the response back incrementally, starting before the full output is complete. Users see the model’s output as it is generated, which can significantly improve the perceived responsiveness of your application.

With streaming enabled, you can process the model’s output as it arrives, updating your user interface or performing other tasks in parallel.
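
The following is a minimal sketch of handling text as it arrives, assuming `client` is an `anthropic.Anthropic()` instance from the Python SDK. `stream_reply`, `print_chunk`, and the `on_text` callback are hypothetical names; in an application, the callback might update your user interface instead of printing.

```python
from typing import Callable


def print_chunk(text: str) -> None:
    """Hypothetical default callback: print each chunk immediately."""
    print(text, end="", flush=True)


def stream_reply(client, prompt: str, on_text: Callable[[str], None] = print_chunk):
    """Hypothetical helper. Assumes `client` is an anthropic.Anthropic() instance."""
    with client.messages.stream(
        model="claude-haiku-5-5",
        max_tokens=1024,
        messages=[{"role": "user", "content": prompt}],
    ) as stream:
        # Hand each text delta to the callback as soon as it arrives
        for text in stream.text_stream:
            on_text(text)
        # The accumulated message includes fields such as stop_reason and usage
        return stream.get_final_message()
```

Keep the callback fast: the loop waits for it to return before it reads the next chunk.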

To learn how to implement streaming for your use case, see [Streaming messages](https://platform.claude.com/docs/en/build-with-claude/streaming).

***

## Next steps

<CardGroup cols={2}>
  <Card title="Claude Cookbook: latency optimization on the Claude API" icon="book" href="https://platform.claude.com/cookbook/latency-optimization-latency-optimization">
    Follow a runnable notebook that builds a latency eval for a sample agent, applies one technique at a time, and checks that output quality stays above a threshold.
  </Card>

  <Card title="Reduce hallucinations" icon="shield" href="https://platform.claude.com/docs/en/test-and-evaluate/strengthen-guardrails/reduce-hallucinations">
    Minimize hallucinations in Claude’s outputs by allowing uncertainty, grounding responses in direct quotes, and verifying claims with citations.
  </Card>

  <Card title="Streaming messages" icon="bolt" href="https://platform.claude.com/docs/en/build-with-claude/streaming">
    Stream Messages API responses incrementally with server-sent events, including text, tool use, and extended thinking deltas.
  </Card>

  <Card title="Claude API skill" icon="terminal" href="https://platform.claude.com/docs/en/agents-and-tools/agent-skills/claude-api-skill">
    Run `/claude-api latency-optimize` in Claude Code to measure where your application waits for the Claude API, and to test changes that shorten the wait without lowering output quality.
  </Card>
</CardGroup>
