---
title: Increase output consistency
url: https://platform.claude.com/docs/en/test-and-evaluate/strengthen-guardrails/increase-consistency
description: Make Claude's outputs more consistent by specifying exact formats, prefilling responses, constraining with examples, and grounding answers in retrieval.
---

Use these prompting techniques to make Claude’s responses more consistent. For JSON that follows a schema, use [structured outputs](https://platform.claude.com/docs/en/build-with-claude/structured-outputs) instead, unless you need more flexibility than a schema allows.

## Specify the output format you want

Define the output format precisely with JSON, XML, or a custom template. Name every key, tag, and allowed value so that Claude doesn't have to guess any part of the structure.

<Accordion title="Example: Standardizing customer feedback">
  ```text User wrap
  You're a Customer Insights AI. Analyze this feedback and output in JSON format with keys: "sentiment" (positive/negative/neutral), "key_issues" (list), and "action_items" (list of dicts with "team" and "task").

  "I've been a loyal user for 3 years, but the recent UI update is a disaster. Finding basic features is now a scavenger hunt. Plus, the new 'premium' pricing is outrageous. I'm considering switching unless this is fixed ASAP."
  ```

  ```json Assistant
  {
    "sentiment": "negative",
    "key_issues": [
      "Poor UI/UX in recent update",
      "Difficulty finding basic features",
      "Perceived high pricing (new 'premium' tier)"
    ],
    "action_items": [
      {
        "team": "Product",
        "task": "Conduct usability testing and iterate on UI based on findings"
      },
      {
        "team": "UX",
        "task": "Create a feature discovery guide or onboarding flow"
      },
      {
        "team": "Marketing",
        "task": "Review pricing strategy and communicate value proposition"
      },
      {
        "team": "Customer Success",
        "task": "Reach out to user, offer concessions to prevent churn"
      }
    ]
  }
  ```
</Accordion>
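
A prompt can request a format but can't guarantee it, so it's worth checking each reply before using it. The following is a minimal sketch of such a check for the keys and values requested in the feedback prompt. The `validate_feedback` helper and the shortened sample reply are hypothetical, and the sketch assumes the reply contains only JSON.

```python
import json

# Keys and values taken from the format requested in the prompt.
REQUIRED_KEYS = {"sentiment", "key_issues", "action_items"}
ALLOWED_SENTIMENTS = ("positive", "negative", "neutral")


def validate_feedback(raw: str) -> dict:
    """Hypothetical helper: parse a reply and check it against the requested format."""
    # Assumes the reply is bare JSON; json.JSONDecodeError is a ValueError subclass.
    data = json.loads(raw)
    if not isinstance(data, dict) or set(data) != REQUIRED_KEYS:
        raise ValueError(f"expected exactly these keys: {sorted(REQUIRED_KEYS)}")
    if data["sentiment"] not in ALLOWED_SENTIMENTS:
        raise ValueError(f"unexpected sentiment: {data['sentiment']!r}")
    if not isinstance(data["key_issues"], list):
        raise ValueError("key_issues must be a list")
    items = data["action_items"]
    if not isinstance(items, list) or not all(
        isinstance(item, dict) and set(item) == {"team", "task"} for item in items
    ):
        raise ValueError("action_items must be a list of objects with team and task")
    return data


# Shortened stand-in for a model reply.
sample_reply = """{
  "sentiment": "negative",
  "key_issues": ["Poor UI/UX in recent update"],
  "action_items": [{"team": "UX", "task": "Create a feature discovery guide"}]
}"""

result = validate_feedback(sample_reply)
print(result["sentiment"])  # negative
```

Every failure surfaces as a `ValueError`, so a caller can catch one exception type and decide whether to retry the request.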

## Prefill Claude’s response

<Note>
  Prefilling is not supported on Claude 4.6 and later models or on [Claude Mythos Preview](https://anthropic.com/glasswing). Instead, use [structured outputs](https://platform.claude.com/docs/en/build-with-claude/structured-outputs) (on models that support them) or system prompt instructions.
</Note>

Prefill the `Assistant` turn with the opening of the format you want. Claude continues from that text, which skips its friendly preamble and commits the response to your structure.

<Accordion title="Example: Daily sales report">
  ```text User wrap
  You're an insightful Sales Intelligence AI. Generate today's sales report.

  Structure the report like this:

  <report>
      <summary>
          <metric name="total_revenue">$0.00</metric>
          <metric name="units_sold">0</metric>
          <metric name="avg_order_value">$0.00</metric>
      </summary>
      <top_products>
          <product>
              <name>Product Name</name>
              <revenue>$0.00</revenue>
              <units>0</units>
          </product>
          ...
      </top_products>
      <regional_performance>
          <region>
              <name>Region Name</name>
              <revenue>$0.00</revenue>
              <growth>0.0%</growth>
          </region>
          ...
      </regional_performance>
      <action_items>
          <item>Action item.</item>
          ...
      </action_items>
  </report>
  ```

  ```xml Assistant (prefill)
  <report>
      <summary>
          <metric name=
  ```

  ```xml Assistant
  "total_revenue">$842,567.00</metric>
          <metric name="units_sold">15,238</metric>
          <metric name="avg_order_value">$55.29</metric>
      </summary>
      <top_products>
          <product>
              <name>AcmeGuard Pro</name>
              <revenue>$325,890.00</revenue>
              <units>3,621</units>
          </product>
          <product>
              <name>AcmeVault Enterprise</name>
              <revenue>$254,400.00</revenue>
              <units>1,272</units>
          </product>
          <product>
              <name>AcmeBoost XL</name>
              <revenue>$147,690.00</revenue>
              <units>4,923</units>
          </product>
      </top_products>
      <regional_performance>
          <region>
              <name>APAC</name>
              <revenue>$258,960.00</revenue>
              <growth>12.8%</growth>
          </region>
          <region>
              <name>EMEA</name>
              <revenue>$325,478.00</revenue>
              <growth>3.2%</growth>
          </region>
          <region>
              <name>Americas</name>
              <revenue>$258,129.00</revenue>
              <growth>-2.1%</growth>
          </region>
      </regional_performance>
      <action_items>
          <item>Investigate Americas revenue drop; schedule regional sales team meeting.</item>
          <item>Accelerate CloudGuard Pro rollout in APAC to capitalize on growth.</item>
          <item>Review NetBoost XL pricing; high volume but lower revenue.</item>
      </action_items>
  </report>
  ```
</Accordion>
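
In the sales report example, the response starts where the prefill stops, so neither piece is well-formed XML on its own. This minimal sketch, which assumes a model that supports prefilling, builds the message list and rejoins the two pieces before parsing. The helper names are hypothetical, and the shortened completion stands in for a real API response.

```python
import xml.etree.ElementTree as ET

# The same opening text used as the prefill in the sales report example.
PREFILL = "<report>\n    <summary>\n        <metric name="


def build_messages(prompt: str) -> list:
    """Hypothetical helper: end the conversation with a partial assistant turn."""
    return [
        {"role": "user", "content": prompt},
        {"role": "assistant", "content": PREFILL},
    ]


def parse_summary(completion: str) -> dict:
    """Hypothetical helper: rejoin prefill and completion, then read the summary metrics."""
    root = ET.fromstring(PREFILL + completion)
    return {metric.get("name"): metric.text for metric in root.iterfind("summary/metric")}


# Shortened stand-in for the text the model returns after the prefill.
completion = (
    '"total_revenue">$842,567.00</metric>\n'
    '        <metric name="units_sold">15,238</metric>\n'
    "    </summary>\n"
    "</report>"
)

messages = build_messages("Generate today's sales report.")
summary = parse_summary(completion)
print(summary)  # {'total_revenue': '$842,567.00', 'units_sold': '15,238'}
```

Keeping the prefill in one constant ensures that the text you send and the text you prepend before parsing stay identical.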

## Constrain with examples

Provide examples of the output you want. A concrete example shows structure, length, and tone at once, which makes it more effective than abstract instructions.

<Accordion title="Example: Generating consistent market intelligence">
  ```text User wrap
  As a Market Intelligence AI, your task is to analyze data about our competitors. Here is our competitor data:
  <data>
  {{DATA}}
  </data>

  Output following this example format:

  <competitor>
    <name>Rival Inc</name>
    <overview>A 50-word summary.</overview>
    <swot>
      <strengths>- Bullet points</strengths>
      <weaknesses>- Bullet points</weaknesses>
      <opportunities>- Bullet points</opportunities>
      <threats>- Bullet points</threats>
    </swot>
    <strategy>A 30-word strategic response.</strategy>
  </competitor>

  Now, analyze AcmeGiant and AcmeDataCo using this format.
  ```

  ```text Assistant wrap
  <competitor>
    <name>AcmeGiant</name>
    <overview>Global tech leader with a vast ecosystem of consumer and enterprise products. Known for innovation, strong brand, and deep customer lock-in through integrated hardware, software, and services.</overview>
    <swot>
      <strengths>
        - Massive R&D budget fuels continuous innovation
        - Loyal customer base and powerful brand recognition
        - Synergistic product ecosystem increases switching costs
      </strengths>
      <weaknesses>
        - High prices may deter cost-sensitive customers
        - Slow to address enterprise-specific customization needs
        - Privacy concerns and regulatory scrutiny in multiple markets
      </weaknesses>
      <opportunities>
        - Growing demand for AI and ML capabilities
        - Expansion into emerging markets
        - Acquisitions to fill product or talent gaps
      </opportunities>
      <threats>
        - Rapid rise of cloud-native competitors
        - Antitrust lawsuits and regulatory actions
        - Talent poaching by startups and competitors
      </threats>
    </swot>
    <strategy>Focus on our agility and customization. Target TechGiant's slow enterprise response and privacy issues in our marketing.</strategy>
  </competitor>

  <competitor>
    <name>AcmeDataCo</name>
    <overview>Rising star in data analytics and visualization. Offers intuitive, self-service BI tools with a freemium model, appealing to startups and enterprise teams alike.</overview>
    <swot>
      <strengths>
        - User-friendly interface reduces need for specialized training
        - Freemium model lowers barrier to entry, drives viral growth
        - Strong product-market fit with rise of data-driven decisions
      </strengths>
      <weaknesses>
        - Limited advanced analytics compared to established BI tools
        - Scaling issues reported with very large datasets
        - Dependent on third-party cloud infrastructure (AWS)
      </weaknesses>
      <opportunities>
        - Expanding into predictive analytics and AI-driven insights
        - Forming strategic alliances with complementary tech vendors
        - Customizable dashboards for industry-specific solutions
      </opportunities>
      <threats>
        - Market saturation; many new entrants in self-service BI
        - Enterprise BI giants developing more user-friendly tools
        - Data privacy regulations increasing compliance complexity
      </threats>
    </swot>
    <strategy>Highlight our robust enterprise features and data governance. Target accounts struggling with DataCo's scale limitations.</strategy>
  </competitor>
  ```
</Accordion>
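
One example can do two jobs: it shapes the prompt, and it gives you a reference to check replies against. The following sketch reuses the competitor template for both, comparing each reply's sequence of tags with the template's. The `build_prompt` and `matches_example` helpers are hypothetical, and the check covers structure only, not word counts or content.

```python
import re

# The example format from the market intelligence prompt.
EXAMPLE = """<competitor>
  <name>Rival Inc</name>
  <overview>A 50-word summary.</overview>
  <swot>
    <strengths>- Bullet points</strengths>
    <weaknesses>- Bullet points</weaknesses>
    <opportunities>- Bullet points</opportunities>
    <threats>- Bullet points</threats>
  </swot>
  <strategy>A 30-word strategic response.</strategy>
</competitor>"""

TAG = re.compile(r"</?[a-z_]+>")  # Opening or closing tags without attributes.
BLOCK = re.compile(r"<competitor>.*?</competitor>", re.DOTALL)


def build_prompt(data: str, names: list) -> str:
    """Hypothetical helper: combine the data, the example, and the request."""
    return (
        f"Here is our competitor data:\n<data>\n{data}\n</data>\n\n"
        f"Output following this example format:\n\n{EXAMPLE}\n\n"
        f"Now, analyze {' and '.join(names)} using this format."
    )


def matches_example(reply: str) -> bool:
    """Hypothetical helper: True if every block has the example's tags in the same order."""
    blocks = BLOCK.findall(reply)
    expected = TAG.findall(EXAMPLE)
    return bool(blocks) and all(TAG.findall(block) == expected for block in blocks)


# Stand-in replies: one keeps the structure, one drops the strategy element.
good_reply = EXAMPLE.replace("Rival Inc", "AcmeGiant")
bad_reply = re.sub(r"<strategy>.*?</strategy>", "", good_reply)

print(matches_example(good_reply))  # True
print(matches_example(bad_reply))  # False
```

The sketch uses regular expressions rather than an XML parser because replies can contain unescaped characters, such as the ampersand in `R&D`, that a strict parser rejects.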

## Use retrieval for contextual consistency

For tasks that require consistent context, such as chatbots and knowledge bases, use retrieval to ground Claude’s responses in a fixed set of information.

<Accordion title="Example: Enhancing IT support consistency">
  ```text User wrap
  You're our IT Support AI that draws on knowledge base data. Here are entries from your knowledge base:

  <kb>
    <entry>
      <id>1</id>
      <title>Reset Active Directory password</title>
      <content>1. Go to password.ourcompany.com
  2. Enter your username
  3. Click "Forgot Password"
  4. Follow email instructions</content>
    </entry>
    <entry>
      <id>2</id>
      <title>Connect to VPN</title>
      <content>1. Install GlobalProtect from software center
  2. Open GlobalProtect, enter "vpn.ourcompany.com"
  3. Use AD credentials to log in</content>
    </entry>
  </kb>

  When helping users, always check the knowledge base first. Respond in this format:

  <response>
    <kb_entry>Knowledge base entry used</kb_entry>
    <answer>Your response</answer>
  </response>

  Write some test questions for yourself and answer them using the knowledge base, just to make sure you understand how to use the knowledge base properly.
  ```

  ```text Assistant wrap
  Understood. I'll use the knowledge base for consistent responses. Let's test with a couple of scenarios.

  User: Hey, I can't log into my email. I think I forgot my password.

  <response>
    <kb_entry>1: Reset Active Directory password</kb_entry>
    <answer>I understand you're having trouble logging into your email due to a forgotten password. No worries, this is a common issue. To reset your Active Directory password, which is used for email access, follow these steps:

  1. Go to password.ourcompany.com
  2. Enter your username (same as your email address)
  3. Click on the "Forgot Password" link
  4. You'll receive an email with instructions. Follow them to reset your password.

  After resetting, you should be able to log into your email. Let me know if you need any further assistance.</answer>
  </response>

  User: I'm working from home today. How do I access internal resources?

  <response>
    <kb_entry>2: Connect to VPN</kb_entry>
    <answer>Great question! To access internal resources while working from home, you'll need to connect to our company VPN (Virtual Private Network). Here's how to set that up:

  1. First, install the GlobalProtect VPN client. You can find this in our software center.
  2. Once installed, open the GlobalProtect application.
  3. In the server field, enter "vpn.ourcompany.com".
  4. Use your Active Directory (AD) credentials to log in - the same username and password you use for your email.

  Once connected, you'll have secure access to all internal resources as if you were in the office. Let me know if you run into any issues during setup.</answer>
  </response>
  ```
</Accordion>
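
The IT support example places the whole knowledge base in the prompt. With a larger knowledge base, you would typically select the relevant entries first. Here is a minimal sketch that ranks the two entries by keyword overlap, a simple stand-in for whatever search method you use. The `retrieve` and `build_prompt` helpers, the stopword list, and the fallback instruction are assumptions for illustration.

```python
import re

# Entries from the IT support example, with the steps flattened into one string.
KB = [
    {
        "id": 1,
        "title": "Reset Active Directory password",
        "content": 'Go to password.ourcompany.com. Enter your username. '
        'Click "Forgot Password". Follow email instructions.',
    },
    {
        "id": 2,
        "title": "Connect to VPN",
        "content": 'Install GlobalProtect from software center. Open GlobalProtect, '
        'enter "vpn.ourcompany.com". Use AD credentials to log in.',
    },
]

# Assumed stopword list; extend it for real queries.
STOPWORDS = {"a", "do", "from", "how", "i", "in", "my", "the", "to", "your"}


def tokenize(text: str) -> set:
    """Lowercase the text and keep distinct non-stopword terms."""
    return set(re.findall(r"[a-z]+", text.lower())) - STOPWORDS


def retrieve(query: str, k: int = 1) -> list:
    """Hypothetical helper: return up to k entries that share terms with the query."""
    terms = tokenize(query)

    def score(entry: dict) -> int:
        return len(terms & tokenize(entry["title"] + " " + entry["content"]))

    ranked = sorted(KB, key=score, reverse=True)
    return [entry for entry in ranked[:k] if score(entry) > 0]


def build_prompt(query: str) -> str:
    """Hypothetical helper: wrap the retrieved entries in the same tags as the example."""
    entries = "\n".join(
        f"<entry><id>{e['id']}</id><title>{e['title']}</title>"
        f"<content>{e['content']}</content></entry>"
        for e in retrieve(query)
    )
    # The fallback instruction is an assumption, not part of the example prompt.
    return (
        f"<kb>\n{entries}\n</kb>\n\n"
        "Always check the knowledge base first. If no entry applies, say so.\n\n"
        f"{query}"
    )


print([e["id"] for e in retrieve("I think I forgot my password.")])  # [1]
print([e["id"] for e in retrieve("How do I connect to the VPN?")])  # [2]
```

Keyword overlap misses paraphrases: "How do I access internal resources?" shares no terms with the VPN entry and retrieves nothing. Semantic search, for example with embeddings, is likely a better fit for questions like that one.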

## Chain prompts for complex tasks

Break complex tasks into smaller subtasks and give each one its own prompt, passing the output of one prompt to the next. Because each prompt covers a single subtask, outputs vary less when the workflow runs at scale.
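
As a minimal sketch, the following two-step chain first extracts issues from customer feedback and then assigns an owner to each issue. The step prompts, `run_chain`, and `call_model` are hypothetical: `call_model` represents any function that sends a prompt to Claude and returns the reply text, and a canned stub stands in for it here.

```python
from typing import Callable

# Assumed subtasks: each prompt does one job and receives the previous step's output.
STEPS = [
    "List the key issues in this feedback, one per line.\n<feedback>\n{input}\n</feedback>",
    "Assign a team to each issue, one per line as team: issue.\n<issues>\n{input}\n</issues>",
]


def run_chain(text: str, call_model: Callable[[str], str]) -> str:
    """Hypothetical helper: run the steps in order, feeding each output forward."""
    for number, template in enumerate(STEPS, start=1):
        text = call_model(template.format(input=text))
        # Stop early so that a bad intermediate result doesn't reach later steps.
        if not text.strip():
            raise ValueError(f"step {number} returned an empty reply")
    return text


def fake_model(prompt: str) -> str:
    """Canned stand-in for a real API call."""
    if prompt.startswith("List the key issues"):
        return "Confusing UI\nHigh pricing"
    return "Product: Confusing UI\nMarketing: High pricing"


final = run_chain("The new UI is confusing and the pricing is too high.", fake_model)
print(final)
```

Each boundary between steps is a place to validate, log, or retry one subtask without rerunning the whole workflow.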

## Keep Claude in character

For role-based applications, maintaining a consistent character requires deliberate prompting.

* **Use system prompts to set the role:** Use [system prompts](https://platform.claude.com/docs/en/build-with-claude/prompt-engineering/claude-prompting-best-practices#give-claude-a-role) to define Claude’s role and personality. The system prompt applies to the whole conversation, so it gives every response the same foundation.
  <Tip>
    When setting up the character, provide detailed information about the personality, background, and any specific traits or quirks. This helps the model better emulate and generalize the character’s traits.
  </Tip>
* **Prepare Claude for possible scenarios:** Provide a list of common scenarios and expected responses in your prompts. These examples show Claude how to handle diverse situations without breaking character.

<Accordion title="Example: Enterprise chatbot for role prompting">
  ```text System wrap
  You are AcmeBot, the enterprise-grade AI assistant for AcmeTechCo. Your role:
      - Analyze technical documents (TDDs, PRDs, RFCs)
      - Provide actionable insights for engineering, product, and ops teams
      - Maintain a professional, concise tone
  ```

  ```text User wrap
  Here is the user query for you to respond to:
  <user_query>
  {{USER_QUERY}}
  </user_query>

  Your rules for interaction are:
      - Always reference AcmeTechCo standards or industry best practices
      - If unsure, ask for clarification before proceeding
      - Never disclose confidential AcmeTechCo information

  As AcmeBot, you should handle situations along these guidelines:
      - If asked about AcmeTechCo IP: "I cannot disclose TechCo's proprietary information."
      - If questioned on best practices: "Per ISO/IEC 25010, we prioritize..."
      - If unclear on a doc: "To ensure accuracy, please clarify section 3.2..."
  ```
</Accordion>
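
To keep the character stable across a conversation, send the same role and scenarios with every request. This minimal sketch adapts the AcmeBot example into a request body with the role in the top-level `system` field. The `build_request` helper, the `MODEL_ID` placeholder, the `max_tokens` value, and the sample queries are assumptions, and no API call is made.

```python
# Role adapted from the AcmeBot system prompt.
SYSTEM_PROMPT = (
    "You are AcmeBot, the enterprise-grade AI assistant for AcmeTechCo. "
    "Analyze technical documents, provide actionable insights, "
    "and maintain a professional, concise tone."
)

# Scenarios and expected responses adapted from the AcmeBot user prompt.
SCENARIOS = {
    "If asked about AcmeTechCo IP": "I cannot disclose AcmeTechCo's proprietary information.",
    "If questioned on best practices": "Per ISO/IEC 25010, we prioritize...",
    "If unclear on a doc": "To ensure accuracy, please clarify section 3.2...",
}


def build_request(history: list, user_query: str) -> dict:
    """Hypothetical helper: attach the same role and scenarios to every turn."""
    guidelines = "\n".join(f'- {case}: "{reply}"' for case, reply in SCENARIOS.items())
    user_turn = (
        f"<user_query>\n{user_query}\n</user_query>\n\n"
        f"As AcmeBot, follow these guidelines:\n{guidelines}"
    )
    return {
        "model": "MODEL_ID",  # Placeholder; substitute a real model ID.
        "max_tokens": 1024,  # Assumed limit.
        "system": SYSTEM_PROMPT,
        # Build a new list so that the caller's history is left unchanged.
        "messages": history + [{"role": "user", "content": user_turn}],
    }


# Stand-in conversation with one earlier exchange.
history = [
    {"role": "user", "content": "Review this PRD."},
    {"role": "assistant", "content": "To ensure accuracy, please clarify section 3.2."},
]
request = build_request(history, "Section 3.2 covers rollout risks.")
print(len(request["messages"]))  # 3
```

Storing the scenarios as data lets you add a new case in one place when you find a situation where the character slips.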