---
title: Reduce hallucinations
url: https://platform.claude.com/docs/en/test-and-evaluate/strengthen-guardrails/reduce-hallucinations
description: Minimize hallucinations in Claude's outputs by allowing uncertainty, grounding responses in direct quotes, and verifying claims with citations.
---

Even the most advanced language models, including Claude, sometimes generate text that is factually incorrect or inconsistent with the given context. This phenomenon, known as “hallucination,” can undermine the reliability of your AI-driven solutions. This guide describes techniques that reduce hallucinations and make Claude’s outputs more accurate and trustworthy.

## Basic hallucination minimization strategies

* **Allow Claude to say “I don’t know”:** Explicitly give Claude permission to admit uncertainty. When the input lacks an answer, having an approved way to decline makes Claude far less likely to fill the gap with a plausible but false guess.

<Accordion title="Example: Analyzing a merger and acquisition report">
  ```text User wrap
  As our M&A advisor, analyze this report on the potential acquisition of AcmeCo by ExampleCorp.

  <report>
  {{REPORT}}
  </report>

  Focus on financial projections, integration risks, and regulatory hurdles. If you're unsure about any aspect or if the report lacks necessary information, say "I don't have enough information to confidently assess this."
  ```
</Accordion>
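
Because the prompt above fixes the exact sentence Claude should use when it is unsure, your application can look for that sentence and route those answers to a person. The following is a minimal sketch, assuming Claude repeats the sentence close to verbatim. The `normalize` and `needs_review` helpers and the sample answers are hypothetical.

```python
# The fallback sentence that the prompt asks Claude to use when it is unsure.
ABSTAIN = "I don't have enough information to confidently assess this."


def normalize(text: str) -> str:
    """Hypothetical helper: unify apostrophes, letter case, and whitespace."""
    return " ".join(text.replace("\u2019", "'").lower().split())


def needs_review(answer: str) -> bool:
    """Hypothetical helper: True if the answer contains the fallback sentence."""
    # Assumption: Claude repeats the sentence close to verbatim. The final
    # period is dropped so the match also works in the middle of a sentence.
    return normalize(ABSTAIN).rstrip(".") in normalize(answer)


# Hypothetical answers standing in for real model output.
confident = "Integration risk is high because the two billing systems overlap."
uncertain = (
    "Regulatory hurdles: I don't have enough information "
    "to confidently assess this."
)

print(needs_review(confident))  # False
print(needs_review(uncertain))  # True
```

A string match only catches the wording you asked for, so a paraphrased admission of uncertainty would pass through unflagged.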

* **Use direct quotes for factual grounding:** For tasks involving long documents (>20k tokens), ask Claude to extract word-for-word quotes before performing the task. This grounds its response in the actual text, which reduces hallucinations.

<Accordion title="Example: Auditing a data privacy policy">
  ```text User wrap
  As our Data Protection Officer, review this updated privacy policy for GDPR and CCPA compliance.
  <policy>
  {{POLICY}}
  </policy>

  1. Extract exact quotes from the policy that are most relevant to GDPR and CCPA compliance. If you can't find relevant quotes, state "No relevant quotes found."

  2. Use the quotes to analyze the compliance of these policy sections, referencing the quotes by number. Only base your analysis on the extracted quotes.
  ```
</Accordion>
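
Word-for-word quotes can also be checked mechanically: a quote that does not appear in the source document was altered or invented. Here is a minimal sketch, assuming Claude puts each quote on its own line in the form `1. "quoted text"` (a format you would need to request in the prompt). The `check_quotes` helper and the sample policy are hypothetical.

```python
import re

# Assumption: each quote is on its own line, formatted as: 1. "quoted text"
QUOTE_LINE = re.compile(r'^\s*(\d+)\.\s*"(.+)"\s*$', re.MULTILINE)


def normalize(text: str) -> str:
    """Collapse whitespace so line wrapping in the source doesn't break matches."""
    return " ".join(text.split())


def check_quotes(response: str, policy: str) -> dict[int, bool]:
    """Hypothetical helper: map each quote number to whether it is in the policy."""
    source = normalize(policy)
    return {
        int(number): normalize(quote) in source
        for number, quote in QUOTE_LINE.findall(response)
    }


# Hypothetical policy text and model output.
policy = "We retain personal data\nfor 30 days. Users may request deletion."
response = (
    '1. "We retain personal data for 30 days."\n'
    '2. "We never share data with third parties."'
)

print(check_quotes(response, policy))  # {1: True, 2: False}
```

Any analysis that cites a quote marked `False` is a candidate for rejection or a retry.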

* **Verify with citations:** Make Claude’s response auditable by having it cite quotes and sources for each of its claims. You can also have Claude verify each claim after it generates a response by finding a supporting quote, and instruct it to retract any claim for which it can’t find one.

<Accordion title="Example: Drafting a press release on a product launch">
  ```text User wrap
  Draft a press release for our new cybersecurity product, AcmeSecurity Pro, using only information from these product briefs and market reports.
  <documents>
  {{DOCUMENTS}}
  </documents>

  After drafting, review each claim in your press release. For each claim, find a direct quote from the documents that supports it. If you can't find a supporting quote for a claim, remove that claim from the press release and mark where it was removed with empty [] brackets.
  ```
</Accordion>
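
The retraction rule in this prompt can also be enforced in code as a second check. This sketch assumes you have already parsed Claude’s review into pairs of claim and supporting quote, with `None` when no quote was found. The `retract_unsupported` helper and the sample text are hypothetical.

```python
from typing import Optional


def normalize(text: str) -> str:
    """Collapse runs of whitespace into single spaces."""
    return " ".join(text.split())


def retract_unsupported(
    draft: str,
    claims: list[tuple[str, Optional[str]]],
    documents: list[str],
) -> str:
    """Hypothetical helper: replace each unsupported claim with empty brackets."""
    sources = [normalize(doc) for doc in documents]
    result = draft
    for claim, quote in claims:
        # Assumption: each claim is copied verbatim from the draft.
        if not claim or claim not in draft:
            raise ValueError(f"Claim not found in draft: {claim!r}")
        needle = normalize(quote or "")
        # A claim survives only if its quote appears in at least one document.
        if not needle or not any(needle in source for source in sources):
            result = result.replace(claim, "[]")
    return result


# Hypothetical brief, draft, and parsed review.
documents = ["AcmeSecurity Pro scans email attachments for malware."]
draft = "AcmeSecurity Pro scans email attachments. It blocks every known threat."
claims = [
    ("AcmeSecurity Pro scans email attachments.", "scans email attachments for malware"),
    ("It blocks every known threat.", None),
]

print(retract_unsupported(draft, claims, documents))
# AcmeSecurity Pro scans email attachments. []
```

The check confirms that a quote exists in the documents. Whether the quote actually supports the claim still requires review by Claude or a person.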

***

## Advanced techniques

* **Chain-of-thought verification:** Use [thinking](https://platform.claude.com/docs/en/build-with-claude/thinking) with `display: "summarized"`, and review the summarized reasoning in the `thinking` blocks when an answer looks wrong. This can reveal faulty logic or assumptions.

* **Best-of-N verification:** Send Claude the same prompt multiple times and compare the outputs. Details that differ across outputs could indicate hallucinations.

* **Iterative refinement:** Feed Claude’s output back in a follow-up prompt, asking it to verify or expand on its previous statements. This can catch and correct inconsistencies.

* **External knowledge restriction:** Explicitly instruct Claude to use only information from the provided documents, not its general knowledge.
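
For chain-of-thought verification, it helps to store the summarized reasoning separately from the final answer so you can inspect it later. The sketch below reads the response content as a list of JSON blocks in which `thinking` blocks carry a `thinking` field and `text` blocks carry a `text` field. The `split_blocks` helper and the sample content are hypothetical.

```python
def split_blocks(content: list[dict]) -> tuple[str, str]:
    """Hypothetical helper: return (summarized reasoning, final answer)."""
    # "thinking" blocks have a "thinking" field; "text" blocks have a "text" field.
    reasoning = [b.get("thinking", "") for b in content if b["type"] == "thinking"]
    answer = [b["text"] for b in content if b["type"] == "text"]
    # Blocks of any other type are ignored.
    return "\n".join(reasoning), "".join(answer)


# Hypothetical content: the summary exposes an assumption the answer hides.
content = [
    {"type": "thinking", "thinking": "No Q4 figure is given, so assume Q4 equals Q3."},
    {"type": "text", "text": "Annual revenue was $8M."},
]

reasoning, answer = split_blocks(content)
print("Reasoning:", reasoning)
print("Answer:", answer)
```

In this sample, the answer states a total as fact, while the summarized reasoning shows that one quarter was assumed.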
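
Best-of-N verification can be sketched as a majority vote over repeated runs, which is one simple way to compare outputs. It assumes short answers that can be compared as strings. The `ask` callable (a wrapper around your API call), `best_of_n`, and the values of `n` and `threshold` are hypothetical.

```python
from collections import Counter
from collections.abc import Callable


def normalize(text: str) -> str:
    """Ignore letter case, extra whitespace, and trailing periods."""
    return " ".join(text.lower().split()).rstrip(".")


def best_of_n(
    ask: Callable[[str], str],  # hypothetical wrapper: prompt in, answer out
    prompt: str,
    n: int = 5,  # assumed sample count
    threshold: float = 0.8,  # assumed minimum share of matching answers
) -> tuple[str, float, bool]:
    """Return (most common answer, agreement ratio, whether runs are consistent)."""
    answers = [normalize(ask(prompt)) for _ in range(n)]
    top, count = Counter(answers).most_common(1)[0]
    agreement = count / n
    return top, agreement, agreement >= threshold


# Canned replies stand in for five separate model calls.
replies = iter(["2019", "2019.", "2021", "2019", "2020"])
result = best_of_n(lambda prompt: next(replies), "When was AcmeCo founded?")
print(result)  # ('2019', 0.6, False)
```

Low agreement is a signal to verify the answer. High agreement is not proof of accuracy, because every run can repeat the same mistake.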
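
Iterative refinement and external knowledge restriction work well together: each follow-up prompt repeats the documents and the restriction, then asks Claude to check its previous answer. This is a minimal sketch; the `ask` callable (a wrapper around your API call), `refine`, `max_rounds`, and the prompt wording are all assumptions to adapt.

```python
from collections.abc import Callable

# Assumed wording for the external knowledge restriction.
RESTRICT = (
    "Use only the information in the documents above, not general knowledge. "
    "If the documents do not contain the answer, say so."
)


def refine(
    ask: Callable[[str], str],  # hypothetical wrapper: prompt in, answer out
    question: str,
    documents: str,
    max_rounds: int = 2,  # assumed cap on follow-up prompts
) -> str:
    """Hypothetical helper: draft an answer, then ask for verified revisions."""
    context = f"<documents>\n{documents}\n</documents>\n\n{RESTRICT}"
    answer = ask(f"{context}\n\n{question}")
    for _ in range(max_rounds):
        revised = ask(
            f"{context}\n\nQuestion: {question}\n\nPrevious answer:\n{answer}\n\n"
            "Check each statement against the documents and return a corrected "
            "answer. If nothing needs to change, repeat the answer exactly."
        )
        # Stop early once a review pass leaves the answer unchanged.
        if revised.strip() == answer.strip():
            break
        answer = revised
    return answer


# Canned replies: a draft, a correction, and an unchanged confirmation.
replies = iter([
    "Revenue was $5M and margins doubled.",
    "Revenue was $5M.",
    "Revenue was $5M.",
])
final = refine(lambda p: next(replies), "Summarize results.", "Revenue was $5M.")
print(final)  # Revenue was $5M.
```

Capping the number of rounds bounds cost and latency if the answer keeps changing.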

<Note>
  These techniques significantly reduce hallucinations, but they don’t eliminate them entirely. Always validate critical information, especially for high-stakes decisions.
</Note>